# tfcompat

`tfcompat OLD NEW` reports every configuration or state that a provider built from checkout NEW treats worse than one built from OLD.
It hosts both providers offline and has Terraform validate and plan the same generated workspaces under each.
A finding is a workspace where NEW's outcome ranks worse than OLD's (from worst to best: error, replace, update, no-op), or where the plans differ in a value that was known in OLD's plan.
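
The ranking rule can be sketched as a comparison of two outcomes. This is a minimal sketch, not the tool's code: `rank`, `is_worse`, and the numbers are hypothetical, and it leaves out the check on known values.

```sh
# Hypothetical helper: prints a number for an outcome, where higher is worse.
# Only the order comes from tfcompat; the numbers are assumptions.
rank() {
  case $1 in
    no-op) echo 0 ;;
    update) echo 1 ;;
    replace) echo 2 ;;
    error) echo 3 ;;
    *) echo "unknown outcome: $1" >&2; return 1 ;;
  esac
}

# Hypothetical helper: is_worse OLD_OUTCOME NEW_OUTCOME succeeds
# only when NEW's outcome ranks strictly worse than OLD's.
is_worse() {
  old=$(rank "$1") && new=$(rank "$2") && [ "$new" -gt "$old" ]
}

is_worse update replace && echo "finding"   # prints "finding"
is_worse error update || echo "no finding"  # prints "no finding"
```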

## Run it

You need Go, Terraform 1.15.0 or later, and a second checkout of the provider. From the repository root, run:

```sh
git worktree add ../old origin/main
go run -C tools/tfcompat ./cmd/tfcompat -seeds "$PWD/tools/tfcompat/seeds.json" "$PWD/../old" "$PWD"
```

The command has two forms:

```
tfcompat [-json] [-terraform PATH] [-work DIR] [-seeds FILE] OLD NEW
tfcompat serve CHECKOUT
```

| Exit code | Meaning |
| --- | --- |
| 0 | Every settable path of OLD was tested, and NEW is no worse. |
| 1 | Findings. A path the tool could not test is a finding of kind `uncovered`. |
| 2 | The tool could not run. |
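
`go run` does not pass on the program's exit code, so a script that must tell 1 from 2 should build the binary first. A minimal sketch, assuming you call it from the repository root; `describe_exit`, `check_compat`, and their messages are hypothetical.

```sh
# Hypothetical helper: prints a short label for a tfcompat exit code.
describe_exit() {
  case $1 in
    0) echo "compatible" ;;
    1) echo "findings" ;;
    2) echo "tool failed" ;;
    *) echo "unexpected exit code $1" ;;
  esac
}

# Hypothetical helper: check_compat OLD NEW builds tfcompat into a temporary
# directory, runs it, prints the label, and returns its exit code.
# Assumption: the current directory is the repository root.
check_compat() {
  bin=$(mktemp -d)/tfcompat
  go build -C tools/tfcompat -o "$bin" ./cmd/tfcompat || return 2
  code=0
  "$bin" -seeds "$PWD/tools/tfcompat/seeds.json" "$1" "$2" || code=$?
  describe_exit "$code"
  return "$code"
}
```

For example, `check_compat "$PWD/../old" "$PWD"` compares the two checkouts, and `check_compat "$PWD" "$PWD"` runs a checkout against itself.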

Keep the `-work` path short, because the paths of the Unix sockets in it must stay under about 100 bytes.

## Read a finding

```
✗ reference  anthropic_beta_agent  [validate] — parts/output.t0_49
      tools.agent_toolset_20260401.configs.name — Unsupported attribute: This object does not have an attribute named "name".
```

The first line shows the kind, the resource type, the stage, and the file. The indented lines are Terraform's message or the values that differ.

To reproduce a finding, go to the stage's workspace under `new/` in the `-work` directory (a `parts/` file is in `<stage>-parts-new/`) and run `tfcompat serve NEW`.
In a second shell in that directory, run the `export` line that `serve` prints. Then run `terraform validate` or `terraform plan -refresh=false`, and add `-destroy` to the plan for the `destroy` stage.
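
The choice of command in the second shell can be sketched as a small function. `replay` is hypothetical, and it assumes that the `validate` stage maps to `terraform validate` and every other stage to a plan.

```sh
# Hypothetical helper: replay STAGE runs the Terraform command for that stage.
# Assumption: the export line from `tfcompat serve` already ran in this shell.
replay() {
  case $1 in
    validate) terraform validate ;;
    fresh | live) terraform plan -refresh=false ;;
    destroy) terraform plan -refresh=false -destroy ;;
    *) echo "unknown stage: $1" >&2; return 1 ;;
  esac
}
```

For a finding marked `[validate]`, run `replay validate`.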

## How it works

1. **Host.** Each provider runs behind a relay that answers `ConfigureProvider` itself, so nothing reaches the network.
2. **Search.** The tool proposes configurations from OLD's schema and keeps those that OLD accepts, until every path is set in at least one kept configuration and every optional path is absent from at least one. It takes values from attribute descriptions (quoted literals, numbers, `Available values`, file paths), from OLD's error messages, and from edge-case probes. Removing such a value from a description can leave a path `uncovered` in the next pull request, where the changed checkout is OLD. To check, run the changed checkout as both OLD and NEW.
3. **Seeds.** Provider settings that are valid only together, such as the AWS and Google Cloud ones, come from `seeds.json`. Add a seed with each new setting of that kind.
4. **Stages.** Both providers go through four stages: `validate` (configurations and a reference to every path), `fresh` (plans from no state), `live` (plans over existing state, unchanged and edited), and `destroy`.
5. **Narrow.** A workspace that changes several values is split until the finding covers one value.

## What it cannot detect

- Anything that calls the API: `Configure`, read, create, update, delete, and import.
- The contents of files that the provider reads.
- A value rule whose limit OLD never states in an error: regular expressions, silent custom checks, and semantic equality.
- A length limit added to an attribute whose description lists its values.
- A plan-time rule that depends on a value other than the first two tried, on two fields being present together, or on one field changing alone. At create, only the first value is planned.
- A rule between two fields that OLD never allows together.
- How NEW plans a configuration that OLD validates but refuses to plan, such as one for an imported resource.
- A destroy that OLD refuses.
- Type changes on computed data source attributes, and on resource attributes that OLD holds only as null.
- That an attribute became sensitive. The finding is a planned update instead.
- The location of a failure tied to no file or resource. It is one finding for the whole workspace.
- Behavior of Terraform versions other than the one it ran with.

## Tests

From `tools/tfcompat`, `go test ./...` runs the mutation table in `tfcompattest/toy_test.go` against the small provider in `internal/toy`. Each row is one change and the findings it must produce.
Add a row for each new class of break that the tool catches. The tests take about a minute. They need Terraform 1.15.0 or later, and skip if `terraform` is not on your `PATH`.
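
Skipped tests do not fail `go test`, so an automated run may want to stop when `terraform` is missing. A minimal sketch, assuming you call it from the repository root; `require_tool` and `run_tests` are hypothetical, and they do not check the Terraform version.

```sh
# Hypothetical helper: fails with a message when a command is not available.
require_tool() {
  command -v "$1" >/dev/null 2>&1 || {
    echo "$1 is not on PATH" >&2
    return 1
  }
}

# Hypothetical helper: runs the tests only when terraform is available.
# Assumption: the current directory is the repository root.
run_tests() {
  require_tool terraform && go test -C tools/tfcompat ./...
}
```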

`tfcompattest` can run the same cases against any plugin-framework provider from that provider's own Go tests. Add a `require` and a `replace` for this module to the provider's `go.mod`, then follow the example in `tfcompattest/kit.go`.
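
One way to add both directives is `go mod edit`. A minimal sketch, assuming a local copy of this module and no `go.work` file; `use_tfcompat` is hypothetical, and `v0.0.0` is a placeholder version that the `replace` overrides.

```sh
# Hypothetical helper: use_tfcompat DIR points the current go.mod at the
# module in DIR. DIR must be absolute or start with ./ or ../.
use_tfcompat() {
  dir=$1
  # Read the module path from DIR instead of hard-coding it.
  module=$(go list -C "$dir" -m) || return 1
  # Assumption: v0.0.0 is a placeholder, as the replace supplies the code.
  go mod edit -require="$module@v0.0.0" -replace="$module=$dir"
}
```

Run it in the provider's module root. Run `go mod tidy` only after a test imports `tfcompattest`, because it drops a `require` that nothing uses.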
